# bufo

The frog. Bufo started life as a custom emoji set (the "bufo pack")
that spread through tech-company workspaces in the late 2010s and never
left. He has a reaction face for every situation and is, by all accounts,
just trying his best.

These GIFs are from the community **bufo** emoji set at
[bufo.zone](https://bufo.zone) and are not covered by this repository's
MIT license. See the top-level `LICENSE` file.

This folder is one example of a character pack: fifteen GIFs and a manifest
mapping them to the seven states. Nine of the GIFs are variants of the idle
state, so the home screen rotates through different blinks and glances
instead of looping one clip.
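
A rough sketch of how that state-to-GIF mapping and the idle rotation could
work. The `states` key, the state names, the file names, and the rotation
follow the manifest format in the top-level README. The helper functions are
only for illustration.

```python
import itertools
import json

# Trimmed manifest: only the "states" key, with two of the seven states.
# Idle is cut to three variants to keep the example short.
MANIFEST = json.loads("""
{
  "states": {
    "idle": ["idle_0.gif", "idle_1.gif", "idle_2.gif"],
    "busy": "busy.gif"
  }
}
""")


def clips_for(manifest, state):
    """Hypothetical helper: return a state's GIFs as a list."""
    entry = manifest["states"][state]
    # A state maps to either one file name or an array of variants.
    return [entry] if isinstance(entry, str) else list(entry)


def playlist(manifest, state):
    """Hypothetical helper: yield a state's GIFs forever, in order."""
    # Arrays rotate: each loop-end advances to the next GIF.
    return itertools.cycle(clips_for(manifest, state))


idle = playlist(MANIFEST, "idle")
print([next(idle) for _ in range(4)])
# ['idle_0.gif', 'idle_1.gif', 'idle_2.gif', 'idle_0.gif']
```

Treating a single GIF as a one-item list means every state goes through the
same loop: a state with one clip repeats it, and a state with variants rotates.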

Drag this folder onto the Hardware Buddy window to install it, or run
`python3 tools/flash_character.py characters/bufo` to flash it over USB.
